**CRITICAL: You MUST complete these steps in order. Do not skip ahead to writing code.**

If you need to fill out a PDF form, first check whether the PDF has fillable form fields. Run this script from this file's directory:
`python scripts/check_fillable_fields.py <file.pdf>`. Depending on the result, go to either the "Fillable fields" or the "Non-fillable fields" section and follow its instructions.

# Fillable fields
If the PDF has fillable form fields:
- Run this script from this file's directory: `python scripts/extract_form_field_info.py <input.pdf> <field_info.json>`. It will create a JSON file with a list of fields in this format:
```
[
  {
    "field_id": (unique ID for the field),
    "page": (page number, 1-based),
    "rect": ([left, bottom, right, top] bounding box in PDF coordinates, y=0 is the bottom of the page),
    "type": ("text", "checkbox", "radio_group", or "choice"),
  },
  // Checkboxes have "checked_value" and "unchecked_value" properties:
  {
    "field_id": (unique ID for the field),
    "page": (page number, 1-based),
    "type": "checkbox",
    "checked_value": (Set the field to this value to check the checkbox),
    "unchecked_value": (Set the field to this value to uncheck the checkbox),
  },
  // Radio groups have a "radio_options" list with the possible choices:
  {
    "field_id": (unique ID for the field),
    "page": (page number, 1-based),
    "type": "radio_group",
    "radio_options": [
      {
        "value": (set the field to this value to select this radio option),
        "rect": (bounding box for the radio button for this option)
      },
      // Other radio options
    ]
  },
  // Multiple choice fields have a "choice_options" list with the possible choices:
  {
    "field_id": (unique ID for the field),
    "page": (page number, 1-based),
    "type": "choice",
    "choice_options": [
      {
        "value": (set the field to this value to select this option),
        "text": (display text of the option)
      },
      // Other choice options
    ],
  }
]
```
- Convert the PDF to PNGs (one image for each page) with this script (run from this file's directory):
`python scripts/convert_pdf_to_images.py <file.pdf> <output_directory>`
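Then analyze the images to determine the purpose of each form field. To locate a field in an image, convert its bounding box from PDF coordinates to image coordinates: scale both axes and flip the y axis, because y=0 is the bottom of the page in `rect` but the top of the image.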
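- Create a `field_values.json` file in this format with the value to enter for each field (the `//` comments are explanatory only; leave them out of the real file, since JSON does not allow comments or trailing commas):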
```
[
  {
    "field_id": "last_name", // Must match the field_id from `extract_form_field_info.py`
    "description": "The user's last name",
    "page": 1, // Must match the "page" value in field_info.json
    "value": "Simpson"
  },
  {
    "field_id": "Checkbox12",
    "description": "Checkbox to be checked if the user is 18 or over",
    "page": 1,
    "value": "/On" // For a checkbox, use its "checked_value" to check it. For a radio group, use one of the "value" entries in "radio_options". For a choice field, use one of the "value" entries in "choice_options".
  },
  // more fields
]
```
- Run the `fill_fillable_fields.py` script from this file's directory to create a filled-in PDF:
`python scripts/fill_fillable_fields.py <input.pdf> <field_values.json> <output.pdf>`
This script verifies that the field IDs and values you provide are valid; if it prints error messages, correct the reported fields and run it again.
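
The PDF-to-image coordinate conversion in the steps above can be sketched as follows. This is a minimal sketch, assuming an unrotated page whose origin is (0, 0); the helper name `pdf_rect_to_image_box` and the sample numbers are hypothetical and not part of the bundled scripts.

```python
# Hypothetical helper; assumes an unrotated page with its origin at (0, 0).
def pdf_rect_to_image_box(rect, pdf_width, pdf_height, image_width, image_height):
    """Convert [left, bottom, right, top] in points to [x0, top, x1, bottom] in pixels."""
    left, bottom, right, top = rect
    x_scale = image_width / pdf_width
    y_scale = image_height / pdf_height
    # Subtracting from the page height flips y: the PDF "top" edge has the
    # larger y value, so it becomes the smaller image y value.
    return [
        left * x_scale,
        (pdf_height - top) * y_scale,
        right * x_scale,
        (pdf_height - bottom) * y_scale,
    ]


# Illustrative values: a 612x792 pt page rendered at 2 pixels per point.
box = pdf_rect_to_image_box([72, 700, 216, 720], 612, 792, 1224, 1584)
print(box)  # [144.0, 144.0, 432.0, 184.0]
```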

# Non-fillable fields
If the PDF doesn't have fillable form fields, you'll add text annotations. First try to extract coordinates from the PDF structure (more accurate), then fall back to visual estimation if needed.

## Step 1: Try Structure Extraction First

Run this script from this file's directory to extract text labels, lines, and checkboxes with their exact PDF coordinates:
`python scripts/extract_form_structure.py <input.pdf> form_structure.json`

This creates a JSON file containing:
- **labels**: Every text element with exact coordinates (x0, top, x1, bottom in PDF points)
- **lines**: Horizontal lines that define row boundaries
- **checkboxes**: Small square rectangles that are checkboxes (with center coordinates)
- **row_boundaries**: Row top/bottom positions calculated from horizontal lines

**Check the results**: If `form_structure.json` has meaningful labels (text elements that correspond to form fields), use **Approach A: Structure-Based Coordinates**. If the PDF is scanned or image-based and has few or no labels, use **Approach B: Visual Estimation**. If most fields were extracted but some are missing, use the **Hybrid Approach**.

---

## Approach A: Structure-Based Coordinates (Preferred)

Use this when `extract_form_structure.py` found text labels in the PDF.

### A.1: Analyze the Structure

Read form_structure.json and identify:

1. **Label groups**: Adjacent text elements that form a single label (e.g., "Last" + "Name")
2. **Row structure**: Labels with similar `top` values are in the same row
3. **Field columns**: An entry area starts just after its label ends (x0 = label.x1 + gap)
4. **Checkboxes**: Use the checkbox coordinates directly from the structure
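
Finding rows and label groups can be sketched as two passes: cluster labels by `top`, then merge neighbors separated by a small horizontal gap. This assumes all labels come from one page and carry a `text` key; the helper names, the 3 pt tolerance, the 6 pt gap, and the sample labels are hypothetical.

```python
# Hypothetical helpers; the "text" key, tolerance, and max_gap are assumptions.
def group_rows(labels, tolerance=3):
    """Cluster labels whose `top` is within `tolerance` of the row's first label."""
    rows = []
    for label in sorted(labels, key=lambda item: item["top"]):
        if rows and label["top"] - rows[-1][0]["top"] <= tolerance:
            rows[-1].append(label)
        else:
            rows.append([label])
    # Order each row left to right.
    return [sorted(row, key=lambda item: item["x0"]) for row in rows]


def merge_adjacent(row, max_gap=6):
    """Join neighboring words in one row into a single label."""
    merged = []
    for label in row:
        if merged and label["x0"] - merged[-1]["x1"] <= max_gap:
            previous = merged[-1]
            previous["text"] += " " + label["text"]
            previous["x1"] = label["x1"]
            previous["top"] = min(previous["top"], label["top"])
            previous["bottom"] = max(previous["bottom"], label["bottom"])
        else:
            merged.append(dict(label))  # copy so the input is not modified
    return merged


labels = [
    {"text": "Last", "x0": 43, "top": 63, "x1": 62, "bottom": 73},
    {"text": "Name", "x0": 65, "top": 63, "x1": 87, "bottom": 73},
    {"text": "First", "x0": 265, "top": 64, "x1": 285, "bottom": 74},
    {"text": "City", "x0": 43, "top": 90, "x1": 60, "bottom": 100},
]
rows = [merge_adjacent(row) for row in group_rows(labels)]
print([[item["text"] for item in row] for row in rows])
# [['Last Name', 'First'], ['City']]
```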

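**Coordinate system**: PDF points, with y=0 at the TOP of the page and y increasing downward. This differs from the `rect` values in the "Fillable fields" section, where y=0 is the bottom of the page.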

### A.2: Check for Missing Elements

The structure extraction may not detect all form elements. Common cases:
- **Circular checkboxes**: Only square rectangles are detected as checkboxes
- **Complex graphics**: Decorative elements or non-standard form controls may be missed
- **Faded or light-colored elements**: May not be extracted

If you see form fields in the PDF images that aren't in form_structure.json, you'll need to use **visual analysis** for those specific fields (see "Hybrid Approach" below).

### A.3: Create fields.json with PDF Coordinates

For each field, calculate entry coordinates from the extracted structure:

**Text fields:**
- entry x0 = label x1 + 5 (small gap after label)
- entry x1 = next label's x0, or row boundary
- entry top = same as label top
- entry bottom = row boundary line below, or label bottom + row_height

**Checkboxes:**
- Use the checkbox rectangle coordinates directly from form_structure.json
- entry_bounding_box = [checkbox.x0, checkbox.top, checkbox.x1, checkbox.bottom]
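
These rules can be sketched in code as follows. The helper names, the `row_right` and `row_lines` parameters (the row's right edge and the y positions of horizontal lines), and the 16 pt fallback height are assumptions for illustration.

```python
# Hypothetical helpers; row_right, row_lines, and row_height are assumptions.
def text_entry_box(label, next_label, row_right, row_lines, row_height=16, gap=5):
    """Return [x0, top, x1, bottom] for the entry area to the right of `label`."""
    x0 = label["x1"] + gap
    # Stop at the next label, or at the row's right edge if there is none.
    x1 = next_label["x0"] if next_label else row_right
    # y grows downward, so the nearest line below has the smallest qualifying y.
    lines_below = [y for y in row_lines if y >= label["bottom"]]
    bottom = min(lines_below) if lines_below else label["bottom"] + row_height
    return [x0, label["top"], x1, bottom]


def checkbox_entry_box(checkbox):
    """Use the detected checkbox rectangle unchanged."""
    return [checkbox["x0"], checkbox["top"], checkbox["x1"], checkbox["bottom"]]


last_name = {"x0": 43, "top": 63, "x1": 87, "bottom": 73}
entry = text_entry_box(last_name, {"x0": 260}, row_right=570, row_lines=[60, 79, 95])
print(entry)  # [92, 63, 260, 79]
```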

Create fields.json using `pdf_width` and `pdf_height` (signals PDF coordinates):
```json
{
  "pages": [
    {"page_number": 1, "pdf_width": 612, "pdf_height": 792}
  ],
  "form_fields": [
    {
      "page_number": 1,
      "description": "Last name entry field",
      "field_label": "Last Name",
      "label_bounding_box": [43, 63, 87, 73],
      "entry_bounding_box": [92, 63, 260, 79],
      "entry_text": {"text": "Smith", "font_size": 10}
    },
    {
      "page_number": 1,
      "description": "US Citizen Yes checkbox",
      "field_label": "Yes",
      "label_bounding_box": [260, 200, 280, 210],
      "entry_bounding_box": [285, 197, 292, 205],
      "entry_text": {"text": "X"}
    }
  ]
}
```

**Important**: Use `pdf_width`/`pdf_height` and coordinates directly from form_structure.json.

### A.4: Validate Bounding Boxes

Before filling, check your bounding boxes for errors:
`python scripts/check_bounding_boxes.py fields.json`

This checks for intersecting bounding boxes and entry boxes that are too small for the font size. Fix any reported errors before filling.

---

## Approach B: Visual Estimation (Fallback)

Use this when the PDF is scanned/image-based and structure extraction found no usable text labels (e.g., all text shows as "(cid:X)" patterns).

### B.1: Convert PDF to Images

`python scripts/convert_pdf_to_images.py <input.pdf> <images_dir/>`

### B.2: Initial Field Identification

Examine each page image to identify form sections and get **rough estimates** of field locations:
- Form field labels and their approximate positions
- Entry areas (lines, boxes, or blank spaces for text input)
- Checkboxes and their approximate locations

For each field, note approximate pixel coordinates (they don't need to be precise yet).

### B.3: Zoom Refinement (CRITICAL for accuracy)

For each field, crop a region around the estimated position to refine coordinates precisely.

**Create a zoomed crop using ImageMagick:**
```bash
magick <page_image> -crop <width>x<height>+<x>+<y> +repage <crop_output.png>
```

Where:
- `<x>, <y>` = top-left corner of crop region (use your rough estimate minus padding)
- `<width>, <height>` = size of crop region (field area plus ~50px padding on each side)

**Example:** To refine a "Name" field estimated around (100, 150):
```bash
mkdir -p crops  # the output directory must exist before magick writes to it
magick images_dir/page_1.png -crop 300x80+50+120 +repage crops/name_field.png
```

(Note: if the `magick` command isn't available, try `convert`, the ImageMagick 6 equivalent, with the same arguments.)
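
When there are many fields, the crop geometry can be computed from each rough estimate instead of by hand. This is a sketch, assuming integer pixel estimates in [x0, top, x1, bottom] order; the helper name and sample box are hypothetical. It clamps the padded region to the image and returns the crop offset, which is needed to map measurements back to the page.

```python
# Hypothetical helper; assumes integer pixel coordinates.
def crop_command(page_image, field_box, image_size, output, padding=50):
    """Return (ImageMagick argument list, crop offset) for a padded field region."""
    x0, top, x1, bottom = field_box
    image_width, image_height = image_size
    # Pad on every side, but keep the region inside the image.
    x = max(0, x0 - padding)
    y = max(0, top - padding)
    width = min(image_width, x1 + padding) - x
    height = min(image_height, bottom + padding) - y
    geometry = f"{width}x{height}+{x}+{y}"
    return ["magick", page_image, "-crop", geometry, "+repage", output], (x, y)


command, offset = crop_command(
    "images_dir/page_1.png", (100, 150, 300, 180), (1700, 2200), "crops/name_field.png"
)
print(command[3], offset)  # 300x130+50+100 (50, 100)
```

The argument list can be passed to `subprocess.run(command, check=True)` once the output directory exists.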

**Examine the cropped image** to determine precise coordinates:
1. Identify the exact pixel where the entry area begins (after the label)
2. Identify where the entry area ends (before next field or edge)
3. Identify the top and bottom of the entry line/box

**Convert crop coordinates back to full image coordinates:**
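- full_x = crop_x + crop_offset_x (position measured inside the crop, plus the `<x>` passed to `-crop`)
- full_y = crop_y + crop_offset_y (position measured inside the crop, plus the `<y>` passed to `-crop`)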

Example: If the crop started at (50, 120) and the entry box starts at (52, 18) within the crop:
- entry_x0 = 52 + 50 = 102
- entry_top = 18 + 120 = 138
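
The same conversion applied to a whole box might look like this. The helper name, the box's right and bottom edges, and the `zoom` parameter (for a crop that was enlarged before measuring) are assumptions added for illustration.

```python
# Hypothetical helper; `zoom` is an assumed extra for enlarged crops.
def crop_box_to_page(box, offset, zoom=1):
    """Map [x0, top, x1, bottom] measured in a crop back to full-image pixels."""
    offset_x, offset_y = offset
    x0, top, x1, bottom = box
    # Undo any enlargement first, then shift by the crop's top-left corner.
    return [
        round(x0 / zoom) + offset_x,
        round(top / zoom) + offset_y,
        round(x1 / zoom) + offset_x,
        round(bottom / zoom) + offset_y,
    ]


page_box = crop_box_to_page([52, 18, 280, 48], (50, 120))
print(page_box)  # [102, 138, 330, 168]
```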

**Repeat for each field**, grouping nearby fields into single crops when possible.

### B.4: Create fields.json with Refined Coordinates

Create fields.json using `image_width` and `image_height` (signals image coordinates):
```json
{
  "pages": [
    {"page_number": 1, "image_width": 1700, "image_height": 2200}
  ],
  "form_fields": [
    {
      "page_number": 1,
      "description": "Last name entry field",
      "field_label": "Last Name",
      "label_bounding_box": [120, 175, 242, 198],
      "entry_bounding_box": [255, 175, 720, 218],
      "entry_text": {"text": "Smith", "font_size": 10}
    }
  ]
}
```

**Important**: Use `image_width`/`image_height` and the refined pixel coordinates from the zoom analysis.
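
The dimensions should be those of the page image you measured, so it is safer to read them from the file than to guess. A minimal sketch, assuming the page images are PNG files, reads them from the PNG header; the helper names are hypothetical.

```python
import struct

PNG_SIGNATURE = b"\x89PNG\r\n\x1a\n"


# Hypothetical helpers; they assume the page images are PNG files.
def png_size(data):
    """Return (width, height) from the IHDR chunk at the start of PNG bytes."""
    if data[:8] != PNG_SIGNATURE or data[12:16] != b"IHDR":
        raise ValueError("not a PNG file")
    # Width and height are two big-endian 32-bit unsigned integers.
    return struct.unpack(">II", data[16:24])


def page_entry(page_number, data):
    """Build one item of the "pages" list in fields.json."""
    width, height = png_size(data)
    return {"page_number": page_number, "image_width": width, "image_height": height}
```

For example, call `page_entry(1, Path("images_dir/page_1.png").read_bytes())` with `Path` imported from `pathlib`.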

### B.5: Validate Bounding Boxes

Before filling, check your bounding boxes for errors:
`python scripts/check_bounding_boxes.py fields.json`

This checks for intersecting bounding boxes and entry boxes that are too small for the font size. Fix any reported errors before filling.

---

## Hybrid Approach: Structure + Visual

Use this when structure extraction works for most fields but misses some elements (e.g., circular checkboxes, unusual form controls).

1. **Use Approach A** for fields that were detected in form_structure.json
2. **Convert PDF to images** for visual analysis of missing fields
3. **Use zoom refinement** (from Approach B) for the missing fields
4. **Combine coordinates**: Keep the PDF coordinates of fields from structure extraction as they are. Convert visually estimated fields from image coordinates to PDF coordinates (no y flip is needed, since both systems put y=0 at the top of the page):
   - pdf_x = image_x * (pdf_width / image_width)
   - pdf_y = image_y * (pdf_height / image_height)
5. **Use a single coordinate system** in fields.json: every box in PDF coordinates, with `pdf_width`/`pdf_height`
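
The conversion in step 4 can be sketched for a full box as follows, using the page sizes and entry box from the Approach A and B examples. The helper name and the two-decimal rounding are assumptions.

```python
# Hypothetical helper; rounding to 2 decimals is an arbitrary choice.
def image_box_to_pdf(box, image_size, pdf_size):
    """Scale [x0, top, x1, bottom] from image pixels to top-origin PDF points."""
    x_scale = pdf_size[0] / image_size[0]
    y_scale = pdf_size[1] / image_size[1]
    x0, top, x1, bottom = box
    # Both systems have y=0 at the top, so only scaling is required.
    return [
        round(x0 * x_scale, 2),
        round(top * y_scale, 2),
        round(x1 * x_scale, 2),
        round(bottom * y_scale, 2),
    ]


pdf_box = image_box_to_pdf([255, 175, 720, 218], (1700, 2200), (612, 792))
print(pdf_box)  # [91.8, 63.0, 259.2, 78.48]
```

The result lands within a point of the structure-based box `[92, 63, 260, 79]` for the same field. Apply the conversion to `label_bounding_box` as well as `entry_bounding_box`.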

---

## Step 2: Validate Before Filling

**Always validate bounding boxes before filling:**
`python scripts/check_bounding_boxes.py fields.json`

This checks for:
- Intersecting bounding boxes (which would cause overlapping text)
- Entry boxes that are too small for the specified font size

Fix any reported errors in fields.json before proceeding.
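
To see what those two conditions mean geometrically, here is a sketch of similar checks. It is not the code in `check_bounding_boxes.py`, whose exact rules may differ, and it does not replace running that script. It assumes boxes in PDF points, treats boxes that only touch as non-overlapping, and skips the size check when `font_size` is absent; the helper names are hypothetical.

```python
from itertools import combinations


# Hypothetical helpers; the real validator's rules may differ.
def intersects(a, b):
    """True if two [x0, top, x1, bottom] boxes overlap (touching edges do not count)."""
    return a[0] < b[2] and b[0] < a[2] and a[1] < b[3] and b[1] < a[3]


def find_problems(form_fields):
    problems = []
    boxes = [
        (field["page_number"], f"{field['description']} ({kind})", field[f"{kind}_bounding_box"])
        for field in form_fields
        for kind in ("label", "entry")
    ]
    # Compare every pair of boxes that sit on the same page.
    for (page_a, name_a, a), (page_b, name_b, b) in combinations(boxes, 2):
        if page_a == page_b and intersects(a, b):
            problems.append(f"overlap: {name_a} / {name_b}")
    # Flag entry boxes shorter than the font size (assumes both are in points).
    for field in form_fields:
        font_size = field.get("entry_text", {}).get("font_size")
        _, top, _, bottom = field["entry_bounding_box"]
        if font_size is not None and bottom - top < font_size:
            problems.append(f"too small: {field['description']}")
    return problems


# The entry starts inside the label (80 < 87) and is only 8 pt tall.
sample = [{
    "page_number": 1,
    "description": "Last name",
    "label_bounding_box": [43, 63, 87, 73],
    "entry_bounding_box": [80, 63, 260, 71],
    "entry_text": {"text": "Smith", "font_size": 10},
}]
print(find_problems(sample))
```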

## Step 3: Fill the Form

The fill script detects the coordinate system from the page keys in fields.json (`pdf_width`/`pdf_height` or `image_width`/`image_height`) and handles the conversion:
`python scripts/fill_pdf_form_with_annotations.py <input.pdf> fields.json <output.pdf>`
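
As a mental model only, that detection and conversion could look like the sketch below; the script's actual logic may differ. It assumes an unrotated page and a target rectangle in bottom-origin [left, bottom, right, top] order; the helper name is hypothetical.

```python
# Hypothetical helper, not the script's code; assumes an unrotated page.
def annotation_rect(box, page, pdf_width, pdf_height):
    """Convert a top-origin fields.json box to a bottom-origin PDF rectangle."""
    if "image_width" in page:
        # Pixel coordinates: scale to points.
        x_scale = pdf_width / page["image_width"]
        y_scale = pdf_height / page["image_height"]
    elif "pdf_width" in page:
        # Already in points: no scaling.
        x_scale = y_scale = 1
    else:
        raise ValueError("page has neither image nor PDF dimensions")
    x0, top, x1, bottom = box
    # Flip y so that 0 is the bottom of the page.
    return [x0 * x_scale, pdf_height - bottom * y_scale, x1 * x_scale, pdf_height - top * y_scale]


page = {"page_number": 1, "pdf_width": 612, "pdf_height": 792}
rect = annotation_rect([92, 63, 260, 79], page, 612, 792)
print(rect)  # [92, 713, 260, 729]
```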

## Step 4: Verify Output

Convert the filled PDF to images and verify text placement:
`python scripts/convert_pdf_to_images.py <output.pdf> <verify_images/>`

If text is mispositioned:
- **Approach A**: Check that you're using PDF coordinates from form_structure.json with `pdf_width`/`pdf_height`
- **Approach B**: Check that `image_width`/`image_height` match the page image you measured and that the boxes are full-image pixel coordinates, not crop coordinates
- **Hybrid**: Ensure coordinate conversions are correct for visually-estimated fields
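
One quick symptom of mixed coordinate systems is an entry box that falls outside the declared page size. A minimal sketch of that check, with a hypothetical helper name, is below. It misses unconverted boxes whose pixel values happen to fit on the page, so still inspect the rendered output.

```python
# Hypothetical helper; catches only boxes that are inverted or off the page.
def out_of_bounds(data):
    """Return descriptions of fields whose entry box does not fit its page."""
    sizes = {}
    for page in data["pages"]:
        prefix = "pdf" if "pdf_width" in page else "image"
        sizes[page["page_number"]] = (page[f"{prefix}_width"], page[f"{prefix}_height"])
    flagged = []
    for field in data["form_fields"]:
        width, height = sizes[field["page_number"]]
        x0, top, x1, bottom = field["entry_bounding_box"]
        if not (0 <= x0 < x1 <= width and 0 <= top < bottom <= height):
            flagged.append(field["description"])
    return flagged


# The second box is still in pixels: x1 = 720 exceeds the 612 pt page width.
data = {
    "pages": [{"page_number": 1, "pdf_width": 612, "pdf_height": 792}],
    "form_fields": [
        {"page_number": 1, "description": "converted", "entry_bounding_box": [92, 63, 260, 79]},
        {"page_number": 1, "description": "unconverted", "entry_bounding_box": [255, 175, 720, 218]},
    ],
}
print(out_of_bounds(data))  # ['unconverted']
```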
