# PDF Processing Advanced Reference

This document contains advanced PDF processing features, detailed examples, and additional libraries not covered in the main skill instructions.

## pypdfium2 Library (Apache/BSD License)

### Overview
pypdfium2 is a Python binding for PDFium (Chromium's PDF library). It renders pages to images quickly, extracts text, and can serve as a permissively licensed replacement for PyMuPDF.

### Render PDF to Images
```python
import pypdfium2 as pdfium
from PIL import Image

# Load PDF
pdf = pdfium.PdfDocument("document.pdf")

# Render page to image
page = pdf[0]  # First page
bitmap = page.render(
    scale=2.0,  # 2.0 x 72 DPI = 144 DPI
    rotation=0  # No extra rotation
)

# Convert to PIL Image
img = bitmap.to_pil()
img.save("page_1.png", "PNG")

# Process multiple pages
for i, page in enumerate(pdf):
    bitmap = page.render(scale=1.5)
    img = bitmap.to_pil()
    img.save(f"page_{i+1}.jpg", "JPEG", quality=90)
```
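
The `scale` argument is a multiplier on PDF points, so it helps to derive it from a target DPI. This is a minimal sketch, assuming the default unit of 1/72 inch and rounding up to whole pixels; `dpi_to_scale` and `rendered_size` are hypothetical helpers, not part of pypdfium2.

```python
import math

POINTS_PER_INCH = 72  # Default PDF unit: 1 point = 1/72 inch


def dpi_to_scale(dpi):
    """Hypothetical helper: turn a target DPI into a render scale factor."""
    return dpi / POINTS_PER_INCH


def rendered_size(width_pt, height_pt, dpi):
    """Hypothetical helper: estimate the bitmap size in pixels.

    Rounding up to whole pixels is an assumption.
    """
    scale = dpi_to_scale(dpi)
    return math.ceil(width_pt * scale), math.ceil(height_pt * scale)


print(dpi_to_scale(144))             # 2.0
print(rendered_size(612, 792, 144))  # (1224, 1584) for a US Letter page
```

For example, `page.render(scale=dpi_to_scale(300))` requests a 300 DPI bitmap.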

### Extract Text with pypdfium2
```python
import pypdfium2 as pdfium

pdf = pdfium.PdfDocument("document.pdf")
for i, page in enumerate(pdf):
    textpage = page.get_textpage()
    text = textpage.get_text_range()
    print(f"Page {i+1} text length: {len(text)} chars")
```

## JavaScript Libraries

### pdf-lib (MIT License)

pdf-lib is a JavaScript library for creating and modifying PDF documents. It runs in any JavaScript environment, including browsers and Node.js.

#### Load and Manipulate Existing PDF
```javascript
import { PDFDocument } from 'pdf-lib';
import fs from 'fs';

async function manipulatePDF() {
    // Load existing PDF
    const existingPdfBytes = fs.readFileSync('input.pdf');
    const pdfDoc = await PDFDocument.load(existingPdfBytes);

    // Get page count
    const pageCount = pdfDoc.getPageCount();
    console.log(`Document has ${pageCount} pages`);

    // Add new page
    const newPage = pdfDoc.addPage([600, 400]);
    newPage.drawText('Added by pdf-lib', {
        x: 100,
        y: 300,
        size: 16
    });

    // Save modified PDF
    const pdfBytes = await pdfDoc.save();
    fs.writeFileSync('modified.pdf', pdfBytes);
}

manipulatePDF().catch(console.error);
```

#### Create Complex PDFs from Scratch
```javascript
import { PDFDocument, rgb, StandardFonts } from 'pdf-lib';
import fs from 'fs';

async function createPDF() {
    const pdfDoc = await PDFDocument.create();

    // Add fonts
    const helveticaFont = await pdfDoc.embedFont(StandardFonts.Helvetica);
    const helveticaBold = await pdfDoc.embedFont(StandardFonts.HelveticaBold);

    // Add page
    const page = pdfDoc.addPage([595, 842]); // A4 size
    const { width, height } = page.getSize();

    // Add text with styling
    page.drawText('Invoice #12345', {
        x: 50,
        y: height - 50,
        size: 18,
        font: helveticaBold,
        color: rgb(0.2, 0.2, 0.8)
    });

    // Add rectangle (header background)
    page.drawRectangle({
        x: 40,
        y: height - 100,
        width: width - 80,
        height: 30,
        color: rgb(0.9, 0.9, 0.9)
    });

    // Add table-like content
    const items = [
        ['Item', 'Qty', 'Price', 'Total'],
        ['Widget', '2', '$50', '$100'],
        ['Gadget', '1', '$75', '$75']
    ];

    let yPos = height - 150;
    items.forEach(row => {
        let xPos = 50;
        row.forEach(cell => {
            page.drawText(cell, {
                x: xPos,
                y: yPos,
                size: 12,
                font: helveticaFont
            });
            xPos += 120;
        });
        yPos -= 25;
    });

    const pdfBytes = await pdfDoc.save();
    fs.writeFileSync('created.pdf', pdfBytes);
}

createPDF().catch(console.error);
```

#### Advanced Merge and Split Operations
```javascript
import { PDFDocument } from 'pdf-lib';
import fs from 'fs';

async function mergePDFs() {
    // Create new document
    const mergedPdf = await PDFDocument.create();

    // Load source PDFs
    const pdf1Bytes = fs.readFileSync('doc1.pdf');
    const pdf2Bytes = fs.readFileSync('doc2.pdf');

    const pdf1 = await PDFDocument.load(pdf1Bytes);
    const pdf2 = await PDFDocument.load(pdf2Bytes);

    // Copy pages from first PDF
    const pdf1Pages = await mergedPdf.copyPages(pdf1, pdf1.getPageIndices());
    pdf1Pages.forEach(page => mergedPdf.addPage(page));

    // Copy specific pages from second PDF (zero-based indices 0, 2, 4 = pages 1, 3, 5)
    const pdf2Pages = await mergedPdf.copyPages(pdf2, [0, 2, 4]);
    pdf2Pages.forEach(page => mergedPdf.addPage(page));

    const mergedPdfBytes = await mergedPdf.save();
    fs.writeFileSync('merged.pdf', mergedPdfBytes);
}

mergePDFs().catch(console.error);
```

### pdfjs-dist (Apache License)

PDF.js is Mozilla's JavaScript library for rendering PDFs in the browser.

#### Basic PDF Loading and Rendering
```javascript
import * as pdfjsLib from 'pdfjs-dist';

// Configure worker (important for performance)
pdfjsLib.GlobalWorkerOptions.workerSrc = './pdf.worker.js';

async function renderPDF() {
    // Load PDF
    const loadingTask = pdfjsLib.getDocument('document.pdf');
    const pdf = await loadingTask.promise;

    console.log(`Loaded PDF with ${pdf.numPages} pages`);

    // Get first page
    const page = await pdf.getPage(1);
    const viewport = page.getViewport({ scale: 1.5 });

    // Render to canvas
    const canvas = document.createElement('canvas');
    const context = canvas.getContext('2d');
    canvas.height = viewport.height;
    canvas.width = viewport.width;

    const renderContext = {
        canvasContext: context,
        viewport: viewport
    };

    await page.render(renderContext).promise;
    document.body.appendChild(canvas);
}

renderPDF().catch(console.error);
```

#### Extract Text with Coordinates
```javascript
import * as pdfjsLib from 'pdfjs-dist';

async function extractText() {
    const loadingTask = pdfjsLib.getDocument('document.pdf');
    const pdf = await loadingTask.promise;

    let fullText = '';

    // Extract text from all pages
    for (let i = 1; i <= pdf.numPages; i++) {
        const page = await pdf.getPage(i);
        const textContent = await page.getTextContent();

        const pageText = textContent.items
            .map(item => item.str)
            .join(' ');

        fullText += `\n--- Page ${i} ---\n${pageText}`;

        // Get text with coordinates (PDF points, origin at the bottom-left of the page)
        const textWithCoords = textContent.items.map(item => ({
            text: item.str,
            x: item.transform[4],
            y: item.transform[5],
            width: item.width,
            height: item.height
        }));
        console.log(`Page ${i} items:`, textWithCoords);
    }

    console.log(fullText);
    return fullText;
}

extractText().catch(console.error);
```
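
Joining items with a space loses line breaks, but the coordinates can recover them. The sketch below assumes the `textWithCoords` objects were exported as JSON and loaded in Python, and that the page is a single unrotated column; `group_into_lines`, `y_tolerance`, and the sample items are made up for illustration.

```python
def group_into_lines(items, y_tolerance=2.0):
    """Hypothetical helper: rebuild text lines from {text, x, y} items.

    Assumes a bottom-left origin, so a larger y is higher on the page.
    """
    lines = []  # Each entry is (baseline_y, items_on_that_line)
    for item in sorted(items, key=lambda it: -it["y"]):
        if lines and abs(lines[-1][0] - item["y"]) <= y_tolerance:
            lines[-1][1].append(item)  # Close enough to share the baseline
        else:
            lines.append((item["y"], [item]))  # Start a new line

    # Order each line left to right before joining
    return [
        " ".join(it["text"] for it in sorted(members, key=lambda it: it["x"]))
        for _, members in lines
    ]


# Made-up sample items
sample_items = [
    {"text": "world", "x": 120, "y": 700.5},
    {"text": "Hello", "x": 50, "y": 700},
    {"text": "Second line", "x": 50, "y": 680},
]
print(group_into_lines(sample_items))  # ['Hello world', 'Second line']
```

Multi-column pages need the items split by `x` first, or lines from adjacent columns will be merged.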

#### Extract Annotations and Forms
```javascript
import * as pdfjsLib from 'pdfjs-dist';

async function extractAnnotations() {
    const loadingTask = pdfjsLib.getDocument('annotated.pdf');
    const pdf = await loadingTask.promise;

    for (let i = 1; i <= pdf.numPages; i++) {
        const page = await pdf.getPage(i);
        const annotations = await page.getAnnotations();

        annotations.forEach(annotation => {
            console.log(`Annotation type: ${annotation.subtype}`);
            console.log(`Content: ${annotation.contents}`);
            console.log(`Coordinates: ${JSON.stringify(annotation.rect)}`);
        });
    }
}
```

## Advanced Command-Line Operations

### poppler-utils Advanced Features

#### Extract Text with Bounding Box Coordinates
```bash
# Extract text with bounding box coordinates (essential for structured data)
pdftotext -bbox-layout document.pdf output.xml

# The XML output contains precise coordinates for each text element
```
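
The file written by `-bbox-layout` can be read with the standard library. This is a minimal sketch, assuming Python 3.8+ (for the `{*}` namespace wildcard) and `page`/`word` elements with `xMin`, `yMin`, `xMax`, and `yMax` attributes; `parse_bbox_words` and the sample markup are made up for illustration.

```python
import xml.etree.ElementTree as ET


def parse_bbox_words(xhtml_text):
    """Hypothetical helper: return (page, word, (xMin, yMin, xMax, yMax)) tuples."""
    root = ET.fromstring(xhtml_text)
    words = []
    # {*} matches the tag regardless of its XML namespace
    for page_num, page in enumerate(root.findall(".//{*}page"), start=1):
        for word in page.findall(".//{*}word"):
            box = tuple(float(word.get(k)) for k in ("xMin", "yMin", "xMax", "yMax"))
            words.append((page_num, word.text, box))
    return words


# Hand-written sample that mimics the assumed output structure
sample_xhtml = """<html xmlns="http://www.w3.org/1999/xhtml"><body><doc>
<page width="612" height="792"><flow><block><line>
<word xMin="72" yMin="70" xMax="110" yMax="82">Total</word>
</line></block></flow></page>
</doc></body></html>"""

print(parse_bbox_words(sample_xhtml))  # [(1, 'Total', (72.0, 70.0, 110.0, 82.0))]
```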

#### Advanced Image Conversion
```bash
# Convert to PNG images with specific resolution
pdftoppm -png -r 300 document.pdf output_prefix

# Convert specific page range with high resolution
pdftoppm -png -r 600 -f 1 -l 3 document.pdf high_res_pages

# Convert to JPEG with quality setting
pdftoppm -jpeg -jpegopt quality=85 -r 200 document.pdf jpeg_output
```

#### Extract Embedded Images
```bash
# Extract embedded images, keeping JPEGs as JPEG (-j) and adding page numbers to file names (-p)
pdfimages -j -p document.pdf page_images

# List image info without extracting
pdfimages -list document.pdf

# Extract images in their original format (the output directory must exist)
mkdir -p images
pdfimages -all document.pdf images/img
```
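
The `-list` output is handy for skipping icons and masks before extracting anything. The sketch below assumes two header lines followed by whitespace-separated columns that start with page, number, type, width, and height; `parse_image_list`, `large_images`, `min_side`, and the sample rows are hypothetical.

```python
def parse_image_list(output):
    """Hypothetical helper: parse the first five columns of `pdfimages -list`."""
    images = []
    for line in output.splitlines()[2:]:  # Assumes a header row and a dashed separator
        fields = line.split()
        if len(fields) < 5:
            continue  # Skip blank or truncated lines
        page, num, kind, width, height = fields[:5]
        images.append({
            "page": int(page),
            "num": int(num),
            "type": kind,
            "width": int(width),
            "height": int(height),
        })
    return images


def large_images(images, min_side=100):
    """Hypothetical helper: keep real images whose shorter side is at least min_side px."""
    return [
        img for img in images
        if img["type"] == "image" and min(img["width"], img["height"]) >= min_side
    ]


# Made-up, shortened sample of the listing
sample_listing = """\
page   num  type   width height color
-------------------------------------
   1     0 image    1200   800  rgb
   1     1 smask    1200   800  gray
   2     2 image      32    32  rgb
"""

print([img["num"] for img in large_images(parse_image_list(sample_listing))])  # [0]
```

To use real data, pass in the `stdout` of `subprocess.run(["pdfimages", "-list", "document.pdf"], capture_output=True, text=True, check=True)`.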

### qpdf Advanced Features

#### Complex Page Manipulation
```bash
# Split PDF into groups of pages
qpdf --split-pages=3 input.pdf output_group_%02d.pdf

# Extract specific pages with complex ranges
qpdf input.pdf --pages input.pdf 1,3-5,8,10-end -- extracted.pdf

# Merge specific pages from multiple PDFs
qpdf --empty --pages doc1.pdf 1-3 doc2.pdf 5-7 doc3.pdf 2,4 -- combined.pdf
```
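
To preview which pages a range selects, it can be expanded in Python. This sketch covers only a subset of qpdf's syntax (page numbers, `a-b` ranges, `z` for the last page, and `rN` for the Nth page from the end); `expand_page_range` is a hypothetical helper, not a qpdf function.

```python
def expand_page_range(spec, total_pages):
    """Hypothetical helper: expand a qpdf-style range into 1-based page numbers."""

    def resolve(token):
        if token == "z":  # Last page
            return total_pages
        if token.startswith("r"):  # rN counts from the end, so r1 is the last page
            return total_pages - int(token[1:]) + 1
        return int(token)

    pages = []
    for part in spec.split(","):
        first, _, last = part.partition("-")
        start = resolve(first)
        end = resolve(last) if last else start
        if not (1 <= start <= total_pages and 1 <= end <= total_pages):
            raise ValueError(f"range {part!r} is outside 1-{total_pages}")
        step = 1 if end >= start else -1  # A descending range reverses the pages
        pages.extend(range(start, end + step, step))
    return pages


print(expand_page_range("1,3-5,8,10-z", 12))  # [1, 3, 4, 5, 8, 10, 11, 12]
print(expand_page_range("z-r3", 12))          # [12, 11, 10]
```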

#### PDF Optimization and Repair
```bash
# Optimize PDF for web (linearize for streaming)
qpdf --linearize input.pdf optimized.pdf

# Remove unused objects and compress
qpdf --optimize-level=all input.pdf compressed.pdf

# Attempt to repair corrupted PDF structure
qpdf --check input.pdf
qpdf --fix-qdf damaged.pdf repaired.pdf

# Show detailed PDF structure for debugging
qpdf --show-all-pages input.pdf > structure.txt
```

#### Advanced Encryption
```bash
# Add password protection with specific permissions
qpdf --encrypt user_pass owner_pass 256 --print=none --modify=none -- input.pdf encrypted.pdf

# Check encryption status
qpdf --show-encryption encrypted.pdf

# Remove password protection (requires password)
qpdf --password=secret123 --decrypt encrypted.pdf decrypted.pdf
```
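
A password passed with `--password=` can show up in shell history and process listings. One way around this is to send it on standard input. This is a sketch assuming qpdf 10.2 or later (for `--password-file`) is on the `PATH`; `decrypt_command` and `decrypt_pdf` are hypothetical helpers.

```python
import subprocess


def decrypt_command(src, dst):
    """Hypothetical helper: build a qpdf call that reads the password from stdin."""
    # Assumes qpdf 10.2+; "-" tells --password-file to read standard input
    return ["qpdf", "--password-file=-", "--decrypt", src, dst]


def decrypt_pdf(src, dst, password):
    """Hypothetical helper: decrypt src into dst without exposing the password."""
    result = subprocess.run(
        decrypt_command(src, dst),
        input=password + "\n",
        text=True,
        capture_output=True,
    )
    # qpdf exits with 0 on success and 3 on success with warnings
    if result.returncode not in (0, 3):
        raise RuntimeError(result.stderr.strip())
```

Call it as `decrypt_pdf("encrypted.pdf", "decrypted.pdf", getpass.getpass())` after importing `getpass`.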

## Advanced Python Techniques

### pdfplumber Advanced Features

#### Extract Text with Precise Coordinates
```python
import pdfplumber

with pdfplumber.open("document.pdf") as pdf:
    page = pdf.pages[0]
    
    # Extract characters with coordinates (y0 is measured from the page bottom)
    chars = page.chars
    for char in chars[:10]:  # First 10 characters
        print(f"Char: '{char['text']}' at x:{char['x0']:.1f} y:{char['y0']:.1f}")
    
    # Extract text by bounding box (x0, top, x1, bottom), with top/bottom measured from the page top
    bbox_text = page.within_bbox((100, 100, 400, 200)).extract_text()
    print(bbox_text)
```
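
pdfplumber reports `y0`/`y1` from the bottom of the page, while `within_bbox` expects `top`/`bottom` measured from the top. A minimal conversion sketch, assuming an unrotated page whose origin is (0, 0); `to_top_left_bbox` is a hypothetical helper.

```python
def to_top_left_bbox(x0, y0, x1, y1, page_height):
    """Hypothetical helper: convert a bottom-left box to (x0, top, x1, bottom).

    Assumes the page origin is (0, 0) and the page is not rotated.
    """
    top = page_height - y1     # The upper edge y1 becomes the distance from the top
    bottom = page_height - y0  # The lower edge y0 becomes the larger value
    return (x0, top, x1, bottom)


# On a 792-point-tall (US Letter) page
print(to_top_left_bbox(100, 592, 400, 692, 792))  # (100, 100, 400, 200)
```

Pass `page.height` as `page_height` when working with a real page.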

#### Advanced Table Extraction with Custom Settings
```python
import pdfplumber
import pandas as pd

with pdfplumber.open("complex_table.pdf") as pdf:
    page = pdf.pages[0]
    
    # Extract tables with custom settings for complex layouts
    table_settings = {
        "vertical_strategy": "lines",
        "horizontal_strategy": "lines",
        "snap_tolerance": 3,
        "intersection_tolerance": 15
    }
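    tables = page.extract_tables(table_settings)
    
    # Convert each table to a DataFrame, treating the first row as the header
    frames = [pd.DataFrame(table[1:], columns=table[0]) for table in tables]
    
    # Visual debugging: overlay the detected edges, intersections, and cells
    img = page.to_image(resolution=150)
    img.debug_tablefinder(table_settings)
    img.save("debug_layout.png")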
```
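
Extracted tables are lists of rows in which cells can be `None` or contain line breaks. This sketch tidies one table into dictionaries, assuming the first row holds unique column names; `table_to_records` and the sample table are made up for illustration.

```python
def table_to_records(table):
    """Hypothetical helper: turn an extracted table into a list of dicts.

    Assumes the first row is a header with unique names.
    """

    def clean(cell):
        # Treat None as empty and collapse line breaks and repeated spaces
        return " ".join((cell or "").split())

    header, *rows = [[clean(cell) for cell in row] for row in table]
    # Drop rows in which every cell is empty
    return [dict(zip(header, row)) for row in rows if any(row)]


# Made-up sample in the shape of one entry from extract_tables()
sample_table = [
    ["Product", "Unit\nPrice"],
    ["Widget", "50"],
    [None, None],
    ["Gadget", None],
]
print(table_to_records(sample_table))
```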

### reportlab Advanced Features

#### Create Professional Reports with Tables
```python
from reportlab.platypus import SimpleDocTemplate, Table, TableStyle, Paragraph
from reportlab.lib.styles import getSampleStyleSheet
from reportlab.lib import colors

# Sample data
data = [
    ['Product', 'Q1', 'Q2', 'Q3', 'Q4'],
    ['Widgets', '120', '135', '142', '158'],
    ['Gadgets', '85', '92', '98', '105']
]

# Create PDF with table
doc = SimpleDocTemplate("report.pdf")
elements = []

# Add title
styles = getSampleStyleSheet()
title = Paragraph("Quarterly Sales Report", styles['Title'])
elements.append(title)

# Add table with advanced styling
table = Table(data)
table.setStyle(TableStyle([
    ('BACKGROUND', (0, 0), (-1, 0), colors.grey),
    ('TEXTCOLOR', (0, 0), (-1, 0), colors.whitesmoke),
    ('ALIGN', (0, 0), (-1, -1), 'CENTER'),
    ('FONTNAME', (0, 0), (-1, 0), 'Helvetica-Bold'),
    ('FONTSIZE', (0, 0), (-1, 0), 14),
    ('BOTTOMPADDING', (0, 0), (-1, 0), 12),
    ('BACKGROUND', (0, 1), (-1, -1), colors.beige),
    ('GRID', (0, 0), (-1, -1), 1, colors.black)
]))
elements.append(table)

doc.build(elements)
```
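
Each `TableStyle` command takes a start and end cell as `(column, row)`, both inclusive, and negative indices count from the end. The sketch below only illustrates that addressing rule; `cells_in_range` is a hypothetical helper, not part of reportlab.

```python
def cells_in_range(start, end, n_cols, n_rows):
    """Hypothetical helper: list the (column, row) cells a style command covers."""

    def resolve(index, size):
        return index + size if index < 0 else index  # -1 means the last column or row

    (col_start, row_start), (col_end, row_end) = start, end
    cols = range(resolve(col_start, n_cols), resolve(col_end, n_cols) + 1)
    rows = range(resolve(row_start, n_rows), resolve(row_end, n_rows) + 1)
    return [(col, row) for row in rows for col in cols]


# The sales table has 5 columns and 3 rows
print(cells_in_range((0, 0), (-1, 0), 5, 3))        # [(0, 0), (1, 0), (2, 0), (3, 0), (4, 0)]
print(len(cells_in_range((0, 1), (-1, -1), 5, 3)))  # 10
```

So `(0, 0), (-1, 0)` styles the header row, and `(0, 1), (-1, -1)` styles every data cell.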

## Complex Workflows

### Extract Figures/Images from PDF

#### Method 1: Using pdfimages (fastest)
```bash
# Extract all images at original quality (the output directory must exist)
mkdir -p images
pdfimages -all document.pdf images/img
```

#### Method 2: Using pypdfium2 + Image Processing
```python
import pypdfium2 as pdfium
from PIL import Image
import numpy as np

def extract_figures(pdf_path, output_dir):
    pdf = pdfium.PdfDocument(pdf_path)
    
    for page_num, page in enumerate(pdf):
        # Render high-resolution page
        bitmap = page.render(scale=3.0)
        img = bitmap.to_pil()
        
        # Convert to numpy for processing
        img_array = np.array(img)
        
        # Simple figure detection (non-white regions)
        mask = np.any(img_array != [255, 255, 255], axis=2)
        
        # Find contours and extract bounding boxes
        # (This is simplified - real implementation would need more sophisticated detection)
        
        # Save detected figures
        # ... implementation depends on specific needs
```

### Batch PDF Processing with Error Handling
```python
import os
import glob
from pypdf import PdfReader, PdfWriter
import logging

logging.basicConfig(level=logging.INFO)
logger = logging.getLogger(__name__)

def batch_process_pdfs(input_dir, operation='merge'):
    pdf_files = glob.glob(os.path.join(input_dir, "*.pdf"))
    
    if operation == 'merge':
        writer = PdfWriter()
        for pdf_file in pdf_files:
            try:
                reader = PdfReader(pdf_file)
                for page in reader.pages:
                    writer.add_page(page)
                logger.info(f"Processed: {pdf_file}")
            except Exception as e:
                logger.error(f"Failed to process {pdf_file}: {e}")
                continue
        
        with open("batch_merged.pdf", "wb") as output:
            writer.write(output)
    
    elif operation == 'extract_text':
        for pdf_file in pdf_files:
            try:
                reader = PdfReader(pdf_file)
                text = ""
                for page in reader.pages:
                    text += page.extract_text()
                
                output_file = pdf_file.replace('.pdf', '.txt')
                with open(output_file, 'w', encoding='utf-8') as f:
                    f.write(text)
                logger.info(f"Extracted text from: {pdf_file}")
                
            except Exception as e:
                logger.error(f"Failed to extract text from {pdf_file}: {e}")
                continue
```
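
Merge order follows the order of the file list, and an alphabetical sort places `chapter10.pdf` before `chapter2.pdf`. A natural sort key avoids that. This is a minimal sketch; `natural_key` and the file names are hypothetical.

```python
import re


def natural_key(path):
    """Hypothetical helper: sort key that compares digit runs as numbers."""
    # Splitting on a captured group alternates text and digits: odd indices are digits
    parts = re.split(r"(\d+)", path)
    return [int(part) if i % 2 else part.lower() for i, part in enumerate(parts)]


# Made-up file names
files = ["chapter10.pdf", "chapter2.pdf", "chapter1.pdf"]
print(sorted(files))                   # ['chapter1.pdf', 'chapter10.pdf', 'chapter2.pdf']
print(sorted(files, key=natural_key))  # ['chapter1.pdf', 'chapter2.pdf', 'chapter10.pdf']
```

Apply it with `pdf_files.sort(key=natural_key)` before the merge loop.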

### Advanced PDF Cropping
```python
from pypdf import PdfWriter, PdfReader

reader = PdfReader("input.pdf")
writer = PdfWriter()

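# Crop page (left, bottom, right, top in points from the bottom-left corner)
# This hides content outside the box; it does not delete it from the file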
page = reader.pages[0]
page.mediabox.left = 50
page.mediabox.bottom = 50
page.mediabox.right = 550
page.mediabox.top = 750

writer.add_page(page)
with open("cropped.pdf", "wb") as output:
    writer.write(output)
```
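
Hard-coded coordinates fit only one page size. The sketch below derives the new box from margins given in millimeters, assuming the default unit of 1/72 inch; `shrink_box` and its parameters are hypothetical.

```python
def shrink_box(box, left_mm, bottom_mm, right_mm, top_mm):
    """Hypothetical helper: trim margins (in mm) off a (left, bottom, right, top) box."""

    def to_points(mm):
        return round(mm * 72 / 25.4, 2)  # 72 points per inch, 25.4 mm per inch

    left, bottom, right, top = box
    new_box = (
        left + to_points(left_mm),
        bottom + to_points(bottom_mm),
        right - to_points(right_mm),
        top - to_points(top_mm),
    )
    if new_box[0] >= new_box[2] or new_box[1] >= new_box[3]:
        raise ValueError("margins are larger than the page")
    return new_box


# One inch off every side of a US Letter page
print(shrink_box((0, 0, 612, 792), 25.4, 25.4, 25.4, 25.4))  # (72.0, 72.0, 540.0, 720.0)
```

Build the input from the `left`, `bottom`, `right`, and `top` values of `page.mediabox` (converted with `float`), then assign the four results back.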

## Performance Optimization Tips

### 1. For Large PDFs
- Stream or iterate over pages instead of loading the entire PDF into memory
- Use `qpdf --split-pages` for splitting large files
- Process pages individually with pypdfium2

### 2. For Text Extraction
- `pdftotext` is fastest for plain text extraction
- Use pdfplumber for structured data and tables
- Avoid `pypdf.extract_text()` for very large documents

### 3. For Image Extraction
- `pdfimages` is much faster than rendering pages
- Use low resolution for previews, high resolution for final output
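
Resolution matters because bitmap memory grows with the square of the DPI. A rough estimate, assuming an uncompressed 8-bit RGB bitmap (3 bytes per pixel); `bitmap_bytes` is a hypothetical helper.

```python
def bitmap_bytes(width_pt, height_pt, dpi, bytes_per_pixel=3):
    """Hypothetical helper: estimate the raw size of one rendered page.

    Assumes 72 points per inch and uncompressed 8-bit RGB pixels.
    """
    width_px = round(width_pt * dpi / 72)
    height_px = round(height_pt * dpi / 72)
    return width_px * height_px * bytes_per_pixel


# US Letter page (612 x 792 points)
print(f"{bitmap_bytes(612, 792, 72) / 1e6:.1f} MB")   # 1.5 MB
print(f"{bitmap_bytes(612, 792, 600) / 1e6:.1f} MB")  # 101.0 MB
```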

### 4. For Form Filling
- pdf-lib maintains form structure better than most alternatives
- Pre-validate form fields before processing
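
Pre-validation can be as simple as comparing the values to fill against the fields the form defines. This is a minimal sketch; `validate_form_values`, the `required` list, and the field names are hypothetical.

```python
def validate_form_values(values, field_names, required=()):
    """Hypothetical helper: list problems to fix before filling a form."""
    problems = []
    for name in values:
        if name not in field_names:
            problems.append(f"unknown field: {name}")  # Often a typo in the name
    for name in required:
        if values.get(name) in (None, ""):
            problems.append(f"missing value: {name}")
    return problems


# Made-up field names and values
form_fields = {"name", "email", "date"}
form_values = {"name": "Ada", "emial": "ada@example.com"}
print(validate_form_values(form_values, form_fields, required=["name", "email"]))
# ['unknown field: emial', 'missing value: email']
```

With pypdf, the field names can come from `set(PdfReader("form.pdf").get_fields() or {})`.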

### 5. Memory Management
```python
from pypdf import PdfReader, PdfWriter

# Split a PDF into files of chunk_size pages so each can be processed separately
def process_large_pdf(pdf_path, chunk_size=10):
    reader = PdfReader(pdf_path)
    total_pages = len(reader.pages)
    
    for start_idx in range(0, total_pages, chunk_size):
        end_idx = min(start_idx + chunk_size, total_pages)
        writer = PdfWriter()
        
        for i in range(start_idx, end_idx):
            writer.add_page(reader.pages[i])
        
        # Process chunk
        with open(f"chunk_{start_idx//chunk_size}.pdf", "wb") as output:
            writer.write(output)
```

## Troubleshooting Common Issues

### Encrypted PDFs
```python
# Handle password-protected PDFs
from pypdf import PdfReader

try:
    reader = PdfReader("encrypted.pdf")
    if reader.is_encrypted:
        reader.decrypt("password")
except Exception as e:
    print(f"Failed to decrypt: {e}")
```

### Corrupted PDFs
```bash
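# Report structural problems without modifying the file
qpdf --check corrupted.pdf

# Attempt a repair by rewriting the file in place (back it up first)
qpdf --replace-input corrupted.pdf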
```
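
In a script, qpdf's exit code tells you whether the rewrite worked: 0 means success, 2 means errors, and 3 means warnings, which is common for a recovered file. This sketch writes to a new file so the original stays intact, assuming `qpdf` is on the `PATH`; `describe_exit_code` and `repair_pdf` are hypothetical helpers.

```python
import subprocess

QPDF_STATUS = {0: "ok", 2: "errors", 3: "warnings"}


def describe_exit_code(code):
    """Hypothetical helper: map a qpdf exit code to a short label."""
    return QPDF_STATUS.get(code, "unknown")


def repair_pdf(src, dst):
    """Hypothetical helper: rewrite src into dst and return (status, messages)."""
    # Assumes qpdf is installed; with no options it reads src and writes a fresh copy
    result = subprocess.run(["qpdf", src, dst], capture_output=True, text=True)
    status = describe_exit_code(result.returncode)
    if status not in ("ok", "warnings"):
        raise RuntimeError(f"qpdf could not repair {src}: {result.stderr.strip()}")
    return status, result.stderr
```

Avoid `check=True` here, since it would treat exit code 3 as a failure.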

### Text Extraction Issues
```python
# Fallback to OCR for scanned PDFs
import pytesseract
from pdf2image import convert_from_path

def extract_text_with_ocr(pdf_path):
    images = convert_from_path(pdf_path)
    text = ""
    for i, image in enumerate(images):
        text += pytesseract.image_to_string(image)
    return text
```
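
OCR is slow, so for documents that mix digital and scanned pages it can be limited to pages with little extractable text. This is a sketch; `text_with_fallback`, the `ocr_page` callback, and the `min_chars` threshold are assumptions to tune for your files.

```python
def text_with_fallback(page_texts, ocr_page, min_chars=20):
    """Hypothetical helper: run OCR only on pages with almost no extracted text.

    ocr_page is a callback that takes a zero-based page index and returns text.
    The min_chars threshold is an assumption.
    """
    result = []
    for index, text in enumerate(page_texts):
        if len(text.strip()) < min_chars:
            text = ocr_page(index)  # Likely a scanned page
        result.append(text)
    return result


# Stand-in callback so the example runs without Tesseract
pages = ["This page has a normal text layer.", "  "]
print(text_with_fallback(pages, lambda i: f"[OCR of page {i + 1}]"))
# ['This page has a normal text layer.', '[OCR of page 2]']
```

A real callback could render one page with `convert_from_path(pdf_path, first_page=i + 1, last_page=i + 1)[0]` and pass it to `pytesseract.image_to_string`.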

## License Information

- **pypdf**: BSD License
- **pdfplumber**: MIT License
- **pypdfium2**: Apache/BSD License
- **reportlab**: BSD License
- **poppler-utils**: GPL-2 License
- **qpdf**: Apache License
- **pdf-lib**: MIT License
- **pdfjs-dist**: Apache License