---
name: pdf
description: Use this skill whenever the user wants to do anything with PDF files. This includes reading or extracting text/tables from PDFs, combining or merging multiple PDFs into one, splitting PDFs apart, rotating pages, adding watermarks, creating new PDFs, filling PDF forms, encrypting/decrypting PDFs, extracting images, and OCR on scanned PDFs to make them searchable. If the user mentions a .pdf file or asks to produce one, use this skill.
license: Complete terms in LICENSE.txt
---

# PDF Processing Guide

## Overview

This guide covers essential PDF processing operations using Python libraries and command-line tools. For advanced features, JavaScript libraries, and detailed examples, see REFERENCE.md. If you need to fill out a PDF form, read FORMS.md and follow its instructions.

## Quick Start

```python
from pypdf import PdfReader, PdfWriter

# Read a PDF
reader = PdfReader("document.pdf")
print(f"Pages: {len(reader.pages)}")

# Extract text
text = ""
for page in reader.pages:
    text += page.extract_text() + "\n"  # Newline keeps pages from running together
```

## Python Libraries

### pypdf - Basic Operations

#### Merge PDFs
```python
from pypdf import PdfWriter, PdfReader

writer = PdfWriter()
for pdf_file in ["doc1.pdf", "doc2.pdf", "doc3.pdf"]:
    reader = PdfReader(pdf_file)
    for page in reader.pages:
        writer.add_page(page)

with open("merged.pdf", "wb") as output:
    writer.write(output)
```

#### Split PDF
```python
from pypdf import PdfReader, PdfWriter

# Write each page to its own file
reader = PdfReader("input.pdf")
for i, page in enumerate(reader.pages):
    writer = PdfWriter()
    writer.add_page(page)
    with open(f"page_{i+1}.pdf", "wb") as output:
        writer.write(output)
```

#### Extract Metadata
```python
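from pypdf import PdfReader

reader = PdfReader("document.pdf")
meta = reader.metadata  # None if the PDF has no document information dictionary
if meta is not None:
    print(f"Title: {meta.title}")
    print(f"Author: {meta.author}")
    print(f"Subject: {meta.subject}")
    print(f"Creator: {meta.creator}")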
```

#### Rotate Pages
```python
reader = PdfReader("input.pdf")
writer = PdfWriter()

page = reader.pages[0]
page.rotate(90)  # Rotate 90 degrees clockwise
writer.add_page(page)

with open("rotated.pdf", "wb") as output:
    writer.write(output)
```

### pdfplumber - Text and Table Extraction

#### Extract Text with Layout
```python
import pdfplumber

with pdfplumber.open("document.pdf") as pdf:
    for page in pdf.pages:
        text = page.extract_text()
        print(text)
```

#### Extract Tables
```python
import pdfplumber

with pdfplumber.open("document.pdf") as pdf:
    for i, page in enumerate(pdf.pages):
        tables = page.extract_tables()
        for j, table in enumerate(tables):
            print(f"Table {j+1} on page {i+1}:")
            for row in table:
                print(row)
```

#### Advanced Table Extraction
```python
# Writing .xlsx files also requires: pip install openpyxl
import pandas as pd
import pdfplumber

with pdfplumber.open("document.pdf") as pdf:
    all_tables = []
    for page in pdf.pages:
        tables = page.extract_tables()
        for table in tables:
            if table:  # Check if table is not empty
                df = pd.DataFrame(table[1:], columns=table[0])  # First row is the header
                all_tables.append(df)

# Combine all tables (columns are aligned by header name)
if all_tables:
    combined_df = pd.concat(all_tables, ignore_index=True)
    combined_df.to_excel("extracted_tables.xlsx", index=False)
```
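
Extracted header rows can contain `None`, empty strings, line breaks, or repeated names, and duplicate column names can make `pd.concat` fail. One way to normalize them, using a hypothetical helper `clean_header` with an assumed `column_N` placeholder naming scheme:

```python
# Hypothetical helper; the column_N and _N suffix conventions are assumptions
def clean_header(row):
    """Return unique, single-line column names for an extracted header row."""
    names = []
    for position, cell in enumerate(row, start=1):
        # Collapse whitespace; fall back to a placeholder for empty cells
        base = " ".join((cell or "").split()) or f"column_{position}"
        name, count = base, 1
        while name in names:  # Append a suffix until the name is unique
            count += 1
            name = f"{base}_{count}"
        names.append(name)
    return names

print(clean_header(["Name", None, "Total\nUSD", "Name"]))
# ['Name', 'column_2', 'Total USD', 'Name_2']
```

Pass `columns=clean_header(table[0])` instead of `columns=table[0]` when building each DataFrame.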

### reportlab - Create PDFs

#### Basic PDF Creation
```python
from reportlab.lib.pagesizes import letter
from reportlab.pdfgen import canvas

c = canvas.Canvas("hello.pdf", pagesize=letter)
width, height = letter

# Add text (coordinates are in points, measured from the bottom-left corner)
c.drawString(100, height - 100, "Hello World!")
c.drawString(100, height - 120, "This is a PDF created with reportlab")

# Add a line
c.line(100, height - 140, 400, height - 140)

# Save
c.save()
```

#### Create PDF with Multiple Pages
```python
from reportlab.lib.pagesizes import letter
from reportlab.platypus import SimpleDocTemplate, Paragraph, Spacer, PageBreak
from reportlab.lib.styles import getSampleStyleSheet

doc = SimpleDocTemplate("report.pdf", pagesize=letter)
styles = getSampleStyleSheet()
story = []

# Add content
title = Paragraph("Report Title", styles['Title'])
story.append(title)
story.append(Spacer(1, 12))

body = Paragraph("This is the body of the report. " * 20, styles['Normal'])
story.append(body)
story.append(PageBreak())

# Page 2
story.append(Paragraph("Page 2", styles['Heading1']))
story.append(Paragraph("Content for page 2", styles['Normal']))

# Build PDF
doc.build(story)
```

#### Subscripts and Superscripts

**IMPORTANT**: Never use Unicode subscript/superscript characters (₀₁₂₃₄₅₆₇₈₉, ⁰¹²³⁴⁵⁶⁷⁸⁹) in ReportLab PDFs. The built-in fonts do not include these glyphs, causing them to render as solid black boxes.

Instead, use ReportLab's XML markup tags in Paragraph objects:
```python
from reportlab.platypus import Paragraph
from reportlab.lib.styles import getSampleStyleSheet

styles = getSampleStyleSheet()

# Subscripts: use <sub> tag
chemical = Paragraph("H<sub>2</sub>O", styles['Normal'])

# Superscripts: use <super> tag
squared = Paragraph("x<super>2</super> + y<super>2</super>", styles['Normal'])
```

For canvas-drawn text (not Paragraph objects), manually adjust the font size and baseline position rather than using Unicode subscripts/superscripts.

## Command-Line Tools

### pdftotext (poppler-utils)
```bash
# Extract text
pdftotext input.pdf output.txt

# Extract text preserving layout
pdftotext -layout input.pdf output.txt

# Extract specific pages
pdftotext -f 1 -l 5 input.pdf output.txt  # Pages 1-5
```

### qpdf
```bash
# Merge PDFs
qpdf --empty --pages file1.pdf file2.pdf -- merged.pdf

# Split pages
qpdf input.pdf --pages . 1-5 -- pages1-5.pdf
qpdf input.pdf --pages . 6-10 -- pages6-10.pdf

# Rotate pages
qpdf input.pdf output.pdf --rotate=+90:1  # Rotate page 1 by 90 degrees clockwise

# Remove password
qpdf --password=mypassword --decrypt encrypted.pdf decrypted.pdf
```

### pdftk (if available)
```bash
# Merge
pdftk file1.pdf file2.pdf cat output merged.pdf

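# Split into one file per page (pg_0001.pdf, pg_0002.pdf, etc.)
pdftk input.pdf burst

# Rotate page 1 so it faces east (90 degrees clockwise)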
pdftk input.pdf rotate 1east output rotated.pdf
```
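
Because these tools may not be installed, it can help to check before calling them from a script. A minimal sketch that builds the qpdf or pdftk merge command shown in this section, assuming hypothetical helpers `merge_command` and `merge` and a preference for qpdf:

```python
import shutil
import subprocess

# Hypothetical helpers; preferring qpdf over pdftk is an assumption
def merge_command(inputs, output):
    """Build a merge command for whichever tool is on PATH."""
    if shutil.which("qpdf"):
        return ["qpdf", "--empty", "--pages", *inputs, "--", output]
    if shutil.which("pdftk"):
        return ["pdftk", *inputs, "cat", "output", output]
    raise RuntimeError("Neither qpdf nor pdftk is installed")

def merge(inputs, output):
    # An argument list avoids shell quoting problems with file names
    subprocess.run(merge_command(inputs, output), check=True)
```

Call it as `merge(["file1.pdf", "file2.pdf"], "merged.pdf")`. qpdf exits with status 3 when it succeeds with warnings, which `check=True` treats as a failure.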

## Common Tasks

### Extract Text from Scanned PDFs
```python
# Requires: pip install pytesseract pdf2image
# Also requires the Tesseract and Poppler system binaries
import pytesseract
from pdf2image import convert_from_path

# Convert PDF to images
images = convert_from_path('scanned.pdf')

# OCR each page
text = ""
for i, image in enumerate(images):
    text += f"Page {i+1}:\n"
    text += pytesseract.image_to_string(image)
    text += "\n\n"

print(text)
```

### Add Watermark
```python
from pypdf import PdfReader, PdfWriter

# Load the first page of an existing watermark PDF
watermark = PdfReader("watermark.pdf").pages[0]

# Apply to all pages
reader = PdfReader("document.pdf")
writer = PdfWriter()

for page in reader.pages:
    page.merge_page(watermark)
    writer.add_page(page)

with open("watermarked.pdf", "wb") as output:
    writer.write(output)
```

### Extract Images
```bash
# Using pdfimages (poppler-utils)
pdfimages -j input.pdf output_prefix

# This extracts all images as output_prefix-000.jpg, output_prefix-001.jpg, etc.
```

### Password Protection
```python
from pypdf import PdfReader, PdfWriter

reader = PdfReader("input.pdf")
writer = PdfWriter()

for page in reader.pages:
    writer.add_page(page)

# The user password opens the file; the owner password grants full permissions
writer.encrypt("userpassword", "ownerpassword")

with open("encrypted.pdf", "wb") as output:
    writer.write(output)
```

## Quick Reference

| Task | Best Tool | Command/Code |
|------|-----------|--------------|
| Merge PDFs | pypdf | `writer.add_page(page)` |
| Split PDFs | pypdf | One page per file |
| Extract text | pdfplumber | `page.extract_text()` |
| Extract tables | pdfplumber | `page.extract_tables()` |
| Create PDFs | reportlab | Canvas or Platypus |
| Command-line merge | qpdf | `qpdf --empty --pages ...` |
| OCR scanned PDFs | pytesseract | Convert to image first |
| Fill PDF forms | pdf-lib or pypdf (see FORMS.md) | See FORMS.md |

## Next Steps

- For advanced pypdfium2 usage, see REFERENCE.md
- For JavaScript libraries (pdf-lib), see REFERENCE.md
- If you need to fill out a PDF form, follow the instructions in FORMS.md
- For troubleshooting guides, see REFERENCE.md
